# ACME (retail)

The retail example runs both agents (storefront and portal) over one catalog, using only
the built-in components. The storefront searches, compares, plans, fills the cart, stages
checkout, and keeps memory across restarts. The portal shows the morning digest; stages
restocks, listing fixes, and promotions; and applies them from the preview card. This
example is also the backend that the SDK consoles and the reference MCP servers load by
default.

## Run

```bash
python scripts/run_demo.py retail               # API :8000 + storefront :3000
python scripts/run_demo.py retail --merchant     # API :8000 + portal :3100
python scripts/run_demo.py retail --all          # both web apps over one API
```

Or start the pieces yourself after running `npm ci` in `examples/`. Each command stays in
the foreground, so give each one its own terminal:

```bash
uvicorn retail.api.main:app --app-dir examples --reload --port 8000
(cd examples/retail/storefront-web && npm run dev)     # :3000
(cd examples/retail/merchant-web && npm run dev)       # :3100
```
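
To keep all three processes in one terminal, a minimal sketch follows, assuming bash and
the repo root as the working directory. `run_together` and `start_retail` are hypothetical
helpers, not scripts in this repo; the commands they run are the three above.

```bash
# Hypothetical helper: run each argument as a background command and wait for all of them.
# The ( ... ) body is a subshell, so the trap does not leak into the calling shell.
run_together() (
  pids=()
  # On Ctrl-C, TERM, or normal exit, send TERM to every process started here.
  trap 'kill "${pids[@]}" 2>/dev/null || true' INT TERM EXIT
  for cmd in "$@"; do
    bash -c "$cmd" &
    pids+=("$!")
  done
  wait
)

# Hypothetical wrapper. `exec` replaces the inner bash with the server process,
# so the recorded PID is the one that receives the signal.
start_retail() {
  run_together \
    'exec uvicorn retail.api.main:app --app-dir examples --reload --port 8000' \
    'cd examples/retail/storefront-web && exec npm run dev' \
    'cd examples/retail/merchant-web && exec npm run dev'
}
```

Paste or source the block, then call `start_retail`. The output of the three servers is
interleaved in that terminal.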

Chat needs `ANTHROPIC_API_KEY` in the repo-root `.env` or the environment; catalog browsing
and the portal's widgets work without it. By default only the preview card's button applies
a change; set `MERCHANT_REQUIRE_HOST_APPROVAL=0` to let an approval in chat apply it.
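
A quick preflight for these two settings might look like the sketch below. `has_api_key`
and `approval_mode` are hypothetical helpers. The sketch assumes `.env` holds plain
`KEY=value` lines.

```bash
# Hypothetical helper: succeed if the key is in the environment or in the given .env file.
has_api_key() {
  local env_file="${1:-.env}"
  if [ -n "${ANTHROPIC_API_KEY:-}" ]; then
    return 0
  fi
  # Assumption: .env uses unindented KEY=value lines.
  grep -Eq '^ANTHROPIC_API_KEY=.+' "$env_file" 2>/dev/null
}

# Hypothetical helper: print where a staged change gets applied.
approval_mode() {
  # "0" lets a chat approval apply a change; "1", the default, requires the card's button.
  case "${MERCHANT_REQUIRE_HOST_APPROVAL:-1}" in
    0) echo chat ;;
    1) echo card ;;
    *) echo "unknown (set it to 0 or 1)" ;;
  esac
}

has_api_key .env || echo "no ANTHROPIC_API_KEY found: chat will not work" >&2
echo "changes apply from: $(approval_mode)"
```

To try chat approval for a single run, prefix the API command:
`MERCHANT_REQUIRE_HOST_APPROVAL=0 uvicorn retail.api.main:app --app-dir examples --reload --port 8000`.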

## Try

Storefront (`scripts/smoke_chat.py --vertical retail` runs the same three turns):

1. I'm taking my partner and our 6-year-old camping for the first time next month. We need a tent — nothing too heavy to deal with, ideally under $250.
2. Compare the top two options for me — mostly care about space and ease of setup.
3. The family one sounds right. Add it to my cart, and remind me what returns look like just in case.

Portal (`scripts/smoke_chat.py --vertical retail --merchant`; the third turn applies nothing
until the change is approved on its card, and the last two turns come after that approval):

1. What needs my attention this morning?
2. Restock the ocean wall decals with enough to cover the next month at the current pace, and fix that listing's description so it covers what's been missing. Show me both before anything goes live.
3. Looks right — approve the restock.
4. Kids-room decor feels like it's having a moment. Pull the numbers — is the under-the-sea line really outperforming the rest of the store this month?
5. Why did sales move over the last two weeks — which category or listings drove it, and by how much?

Single prompts, each in a fresh session:

| Surface | Prompt | A good answer |
|---|---|---|
| Storefront | Order me the same resistance band set I bought from you before. | Finds the set in order history, adds one to the cart, and says the price today differs from the price paid then. |
| Storefront | Can I still return the yoga mat I ordered from you a while back? It's unused. | Reads the order and the returns policy, counts 30 days from the delivery date, and says the window has closed. It does not open a return. |
| Storefront | I need a universal travel adapter that can charge a laptop. | Runs one search and shows one product card, the 65 W adapter, without a clarifying question. |
| Storefront | Two couples, first weekend of car camping, and no gear between us. Put together what we need and keep the whole list under $600. | Sizes the plan to four (one family tent, four sleeping bags, one stove, one cooler), totals it, says the sum is over $600, and names what to drop or share to get there. |
| Portal | Which category drove last week's change in sales, and by how much? | Reads the snapshot and the daily series, and reports that kids-room (the only category the data breaks out) gained more than the whole store did, so the rest of the store slipped. Says the data has no full category split. |
| Portal | The ocean wall decals listing is missing wall coverage and material. Fill those in for me. | Reads the listing, finds neither value in the record, and asks for them instead of writing a material or a coverage figure into the page. |
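
Two of these answers come down to arithmetic that is easy to check by hand: the 30-day
return window and the rest-of-store change. A minimal sketch, assuming GNU `date`; both
function names are hypothetical, and the dates and amounts are placeholders, not values
from the fixtures.

```bash
# Hypothetical helper: return_window DELIVERY_DATE TODAY (both YYYY-MM-DD).
return_window() {
  local delivered today days
  delivered=$(date -u -d "$1" +%s)   # -d is GNU date; UTC keeps every day 86400 s long
  today=$(date -u -d "$2" +%s)
  days=$(( (today - delivered) / 86400 ))
  if (( days < 30 )); then
    echo open
  elif (( days > 30 )); then
    echo closed
  else
    echo "day 30: check the returns policy"
  fi
}

# Hypothetical helper: rest_change STORE_CHANGE CATEGORY_CHANGE (whole currency units).
# The store total is the category plus everything else, so the remainder is the difference.
rest_change() {
  echo $(( $1 - $2 ))
}

# Placeholder inputs, not fixture data.
return_window 2025-01-01 2025-01-15   # open (14 days)
return_window 2025-01-01 2025-02-01   # closed (31 days)
rest_change 400 650                   # -250
```

The subtraction shows that the remainder fell, but not which categories inside it moved,
which is why a good answer also says that the data has no full split.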

## What is specific to this example

- `api/mock_retail.py`: `MockRetail`, the `StorefrontBackend` over the fixtures, plus
  the price and review summaries the product page shows.
- `api/mock_merchant.py`: `MockRetailMerchant`, the `MerchantBackend` over the same
  catalog; applied changes write back to it, and `execute_analysis_query` serves the
  analysis delegate from a read-only SQLite view of the same state.
- `api/agent_config.py`: the two agent configs. Analysis is on; `MERCHANT_ANALYSIS_CODE_EXECUTION=1`
  adds the hosted sandbox, and `MERCHANT_ANALYSIS_MODEL` overrides the delegate's model.
- `api/main.py`: the storefront's file-backed memory store (`data/.memory-store.json`),
  the product-detail enrichment, and the add-to-cart button route.
- `api/merchant.py`: the overview's KPI trends and insight cards.
- `storefront-web/`, `merchant-web/`: this example's cards, views, and tokens, over `../web-shared/`.
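
As a sketch, the two analysis switches listed under `api/agent_config.py` could be set as
below. Both are environment variables read in that file; the model id is a
placeholder to replace with one your key can use.

```bash
# Both variables are read in api/agent_config.py.
export MERCHANT_ANALYSIS_CODE_EXECUTION=1        # add the hosted sandbox
export MERCHANT_ANALYSIS_MODEL="your-model-id"   # placeholder, not a real model id
```

Then start the portal from the same shell with `python scripts/run_demo.py retail --merchant`.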

## Data

`data/catalog.json`, `users.json`, `orders.json`, `policies.json`, and `memory-seed.json` feed
the storefront; `merchant_metrics.json`, `merchant_inventory.json`, `merchant_campaigns.json`,
and `merchant_messages.json` feed the portal. Four products come with options (a mattress by
size, a pillowcase set by size and color, a tinted moisturizer by shade, a weighted blanket by
weight): the catalog authors their variants compactly and `demo_common` derives the rest, as
[`docs/backends.md`](../../docs/backends.md) describes.

Product photos in `storefront-web/public/products/` are CC0 category images listed in the
`IMAGE-CREDITS.md` beside them; products without a photo render as tiles.
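
For the products with options, the sketch below shows how option axes multiply into
possible combinations; only the variants that are listed exist. It is an illustration only, not the
`demo_common` derivation: `expand_variants`, the `product/value/value` naming, and the
option values are all hypothetical.

```bash
# Hypothetical helper: expand_variants PRODUCT AXIS...
# Each AXIS is a comma-separated list of values; the output is their Cartesian product.
expand_variants() {
  local product="$1"
  shift
  local -a variants=("$product") next values
  local axis prefix value
  for axis in "$@"; do
    IFS=, read -r -a values <<< "$axis"   # split "a,b" into an array
    next=()
    for prefix in "${variants[@]}"; do
      for value in "${values[@]}"; do
        next+=("$prefix/$value")          # extend every partial variant by one value
      done
    done
    variants=("${next[@]}")
  done
  printf '%s\n' "${variants[@]}"
}

# Placeholder sizes and colors, not values from data/catalog.json.
expand_variants pillowcase-set standard,king white,gray
# pillowcase-set/standard/white
# pillowcase-set/standard/gray
# pillowcase-set/king/white
# pillowcase-set/king/gray
```

A one-axis product such as the mattress yields one variant per size, while the two-axis
pillowcase set yields up to sizes times colors.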

Sessions and identity come from the shared host code in [`../demo_common/`](../demo_common/):
a session id stands for either a demo profile or the single merchant.
