# Product image credits

Every image in this directory is either dedicated to the public domain under [CC0 1.0](https://creativecommons.org/publicdomain/zero/1.0/)
or already a public-domain work. Sources are listed for provenance only; CC0 requires no attribution.
Images were curated so that no real brand, logo, or identifiable person appears. Each one illustrates
the *category* of a fictional ACME product; none depicts the fictional product itself.
Products without an image here intentionally fall back to the storefront's built-in emoji tiles.

| File | Fictional product | Source | Creator | License |
|---|---|---|---|---|
| `AR-1002.webp` | ACME Signature 15-Bar Espresso Machine with Steam Wand | [flickr](https://www.flickr.com/photos/147875007@N03/32191471803) | Rawpixel Ltd | CC0 1.0 |
| `AR-1106.webp` | ACME Select 1080p Webcam with Auto-Framing | [rawpixel](https://www.rawpixel.com/image/5907091/photo-image-public-domain-technology-computer) | — | CC0 1.0 |
| `AR-1108.webp` | ACME Select LED Desk Lamp with Wireless Charger | [flickr](https://www.flickr.com/photos/135396164@N05/42381074432) | freestocks.org | CC0 1.0 |
| `AR-1401.webp` | ACME Playroom Stacking Wooden Block Set (54 pc) | [rawpixel](https://www.rawpixel.com/image/5949752/free-public-domain-cc0-photo) | — | CC0 1.0 |
| `AR-1407.webp` | ACME Playroom National Parks 1000-Piece Puzzle | [rawpixel](https://www.rawpixel.com/image/3337958/free-photo-image-puzzle-cc0-creative-commons) | — | CC0 1.0 |
| `AR-1501.webp` | ACME Paws Orthopedic Memory Foam Dog Bed, Large | [flickr](https://www.flickr.com/photos/36943025@N07/16795551505) | L's pets & stuff | CC0 1.0 |
| `AR-1508.webp` | ACME Paws 10-Gallon Aquarium Starter Kit | [flickr](https://www.flickr.com/photos/43296902@N00/103922316) | Dennis S. Hurd | CC0 1.0 |
| `AR-2104.webp` | ACME Makers 300-Piece Meadow Puzzle | [rawpixel](https://www.rawpixel.com/image/5924996/photo-image-public-domain-free-game) | — | CC0 1.0 |
| `AR-2108.webp` | ACME Playroom Solar System Poster Set (4 pc) | [rawpixel](https://www.rawpixel.com/image/7689067/map-the-solar-system) | libraryofcongress | Public domain (1880s print, Library of Congress) |
